# What is in sweep.jsonl

Every attempt ran with prompt caching on (each line's `caching` field says "on").

Of the 15,246 task attempts run, across 3 rounds and 33 settings, 15,172 count.

The file is about 8.4 MB.

74 attempts were left out, by rule:

- cold cache on the first request: 67
- a request was retried: 7
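
A quick check that these counts agree with each other. Every number comes from this section; reading the quotient as "tasks per setting per round" is an assumption that holds only if each setting ran the same number of tasks in each round.

```python
run = 15_246
left_out = {"cold cache on the first request": 67, "request tried again": 7}

# Attempts that count are the attempts run, less every exclusion.
counted = run - sum(left_out.values())

# Assumption: attempts are spread evenly over rounds and settings.
rounds, settings = 3, 33
per_cell, remainder = divmod(run, rounds * settings)

print(counted)              # 15172
print(per_cell, remainder)  # 154 0
```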

## What is in baseline.jsonl

No request behind these lines carried `cache_control` (each line's `caching` field says "off").

All 462 task attempts run, across 3 rounds and 1 setting, count.

Left out, by rule: none.
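
A minimal sketch for recounting lines, rounds, settings, and caching values in either file. It assumes one JSON object per line and treats a setting as a distinct combination of the six Config fields. `summarize` is a hypothetical helper, not part of latency_stats.py, and the two sample lines hold made-up values.

```python
import json

CONFIG_FIELDS = ("model", "effort", "thinking", "speed", "loop", "commentary")


def summarize(lines):
    """Hypothetical helper: count what a JSONL results file contains."""
    rows = [json.loads(line) for line in lines if line.strip()]
    return {
        "lines": len(rows),
        "rounds": len({row["round"] for row in rows}),
        # Assumption: one setting per distinct tuple of the Config fields.
        "settings": len({tuple(row[f] for f in CONFIG_FIELDS) for row in rows}),
        "caching": sorted({row["caching"] for row in rows}),
    }


# Made-up sample: one setting, two rounds, caching off.
config = dict.fromkeys(CONFIG_FIELDS, "example")
sample = [json.dumps({**config, "round": r, "caching": "off"}) for r in (1, 2)]

summary = summarize(sample)
print(summary)  # {'lines': 2, 'rounds': 2, 'settings': 1, 'caching': ['off']}
```

An open file is also an iterable of lines, so `summarize` accepts one directly.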

## Fields in both files

Each line is one task attempt. `Sweep` in latency_stats.py reads these fields:

- `round`
- the six `Config` fields: `model`, `effort`, `thinking`, `speed`, `loop`, `commentary`
- `caching` ("on" in sweep.jsonl, "off" in baseline.jsonl), which the notebook's [Prompt caching](../latency_optimization.ipynb#prompt-caching) section uses to compare the baseline with and without caching
- `task`, `type`, `level`, and `cluster`: a task's id, its job, its level, and the group of tasks redrawn together (the task's own id when tasks are independent)
- `correct`
- `secs`
- the four token counts priced in `PRICE`: `input_tokens`, `cache_write`, `cache_read`, `output_tokens`
- `call_secs`, `call_first_token_secs`, `call_output_tokens`, and `call_thinking_tokens`, each with one entry per model call

`secs` and `call_secs` are the service's own timing of each request, less a step that only our test harness adds, plus a fixed 0.13 seconds per call to stand in for the network. `call_first_token_secs` is the service's own time to each call's first generated token (thinking included), plus the same fixed 0.13 seconds. `call_thinking_tokens` is the part of each call's output tokens that was thinking.

When a call thinks before it writes, its first token is a thinking token, so nothing readable reaches the client at that moment. The notebook estimates when a task's first visible token arrives by adding the time the first call spent thinking, computed at that call's own rate of output.

## What is in race.jsonl

This file holds the final run behind the notebook's [Putting it all together](../latency_optimization.ipynb#putting-it-all-together) section: 9 shortlisted model settings (Haiku 5.5 and Sonnet 5.5 at every effort, Opus 5.5 with fast mode at every effort), each with prefetch on or off and bigger pages on or off.

All 16,632 task attempts run, across 3 rounds and 36 settings, count. The notebook leaves out the 4 settings with Haiku 5.5 at `low`, which fell short of its 95% bar on the baseline loop, and ranks the other 32. Every attempt ran with prompt caching on, and each setting's cache was written before its tasks started, so no counted attempt found it cold.
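
A short sketch of how the 36 and 32 settings follow from the shortlist. It assumes prefetch and bigger pages were switched independently, giving four variants per model setting, and that attempts were spread evenly over rounds and settings.

```python
from itertools import product

model_settings = 9

# Assumption: prefetch and bigger pages toggle independently.
variants = list(product([False, True], repeat=2))
settings = model_settings * len(variants)

# Leaving out one model setting (Haiku 5.5 at low) drops all its variants.
ranked = settings - len(variants)

# Assumption: every setting ran the same number of tasks in each round.
per_cell, remainder = divmod(16_632, 3 * settings)

print(settings, ranked)     # 36 32
print(per_cell, remainder)  # 154 0
```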

The run had no time limit, and 49 attempts, all on Haiku 5.5 at `high`, ran past the notebook's 60-second `TIME_LIMIT`. The file keeps them as they ran. The notebook reads it with `stop=TIME_LIMIT`, which scores each one as `run_task()` would have left it: stopped at 60 seconds with nothing recorded, and therefore wrong.
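
A minimal sketch of that scoring rule. `apply_stop` is a hypothetical helper, not the notebook's code; it assumes `correct` is a boolean and leaves token counts and per-call fields untouched, which the real reader may handle differently. The sample attempts are made up.

```python
TIME_LIMIT = 60.0


def apply_stop(attempt, stop):
    """Hypothetical helper: score an attempt as if it had been cut off."""
    if attempt["secs"] <= stop:
        return attempt
    # Past the limit: cap the time and mark it wrong, on a copy.
    return {**attempt, "secs": stop, "correct": False}


# Made-up attempts: one inside the limit, one past it.
attempts = [{"secs": 12.5, "correct": True}, {"secs": 75.0, "correct": True}]
scored = [apply_stop(a, TIME_LIMIT) for a in attempts]

print(scored[1])  # {'secs': 60.0, 'correct': False}
```

Applying the limit at read time keeps the raw timings in the file intact.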

The fields are those of sweep.jsonl, plus two more: `call_first_visible_secs`, each model call's seconds to its first text or tool call, measured directly; and `first_cache_read`, the first call's cache read. Seconds in this file are timed by the client that ran the loop, from the start of each request to its last event, so they include the network.
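
A small sketch of reading the two extra fields. It assumes `first_cache_read` is a token count, so zero would mean a cold cache, and that `call_first_visible_secs` has one entry per model call. Both helper names are hypothetical and the sample values are made up.

```python
def found_cold_cache(attempt):
    """Hypothetical helper. Assumption: zero tokens read means a cold cache."""
    return attempt["first_cache_read"] == 0


def first_visible_secs(attempt):
    """Hypothetical helper: the first call's measured time to text or a tool call."""
    return attempt["call_first_visible_secs"][0]


# Made-up attempt with two model calls and a warm cache.
attempt = {"first_cache_read": 2048, "call_first_visible_secs": [1.5, 0.75]}

print(found_cold_cache(attempt))    # False
print(first_visible_secs(attempt))  # 1.5
```

These seconds come from the client's clock, while sweep.jsonl uses the service's timing plus a fixed 0.13 seconds, so the two files are not timed the same way.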
